# Claude for Office — Direct Cloud Setup

Admin tooling for configuring the Claude Office add-in to call your own cloud
(Vertex AI, Bedrock, or an LLM gateway) instead of Anthropic's API.

## Install

```bash
claude plugin marketplace add anthropics/financial-services
claude plugin install claude-for-msft-365-install@claude-for-financial-services
```

Then, inside a `claude` session, run `/claude-for-msft-365-install:setup`.

## Update

Pull the latest version of the plugin:

```bash
claude plugin update claude-for-msft-365-install@claude-for-financial-services
```

Restart the session to apply the update. Re-run
`/claude-for-msft-365-install:setup` only if you need to regenerate the manifest
with new options.
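
If you do regenerate, a snapshot taken beforehand shows what the new options
changed. This is a minimal sketch: both helper functions are hypothetical (not
part of the plugin), and `manifest.xml` is an assumed filename, so substitute
the path where setup wrote your manifest.

```bash
# Hypothetical helper: keep a copy of the manifest next to the original.
snapshot_manifest() {
  cp "$1" "$1.bak"
}

# Hypothetical helper: print "unchanged" or "changed"; any diff goes to stderr.
manifest_changed() {
  if cmp -s "$1.bak" "$1"; then
    echo "unchanged"
  else
    diff -u "$1.bak" "$1" >&2 || true   # diff exits 1 when the files differ
    echo "changed"
  fi
}

# Usage (manifest.xml is an assumed filename):
#   snapshot_manifest manifest.xml
#   ...re-run setup in the session...
#   manifest_changed manifest.xml
```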

## Bootstrap

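For per-user MCP servers, skills, or dynamic config, host a bootstrap endpoint
and point the add-in at it. The command that builds the endpoint ships with this
plugin, so install the plugin first if you have not already: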

```bash
claude plugin marketplace add anthropics/financial-services   # if not already added
claude plugin install claude-for-msft-365-install@claude-for-financial-services
```

Then, inside a `claude` session, run `/claude-for-msft-365-install:bootstrap`.

## Commands

| Command | What it does |
|---|---|
| `/claude-for-msft-365-install:setup` | Run the interactive wizard: provision cloud resources, handle admin consent, write the manifest |
| `/claude-for-msft-365-install:manifest` | Generate the customized add-in manifest XML |
| `/claude-for-msft-365-install:consent` | Generate the Azure admin consent URL for the add-in's app registration |
| `/claude-for-msft-365-install:update-user-attrs` | Write per-user config via Microsoft Graph extension attributes |
| `/claude-for-msft-365-install:bootstrap` | Build the bootstrap endpoint: per-user MCP servers, skills, dynamic config |
| `/claude-for-msft-365-install:debug` | Diagnose deployment issues: stale config, connection failures, missing add-in |
| `/claude-for-msft-365-install:export-data` | Export a copy of a user's chat history, skills, and MCP registrations |

## Exporting user data

Chat history, uploaded skills, MCP registrations, memory, and settings live in browser
storage on the user's own machine. Anthropic does not back up this data and
cannot restore it into the add-in.

The export scripts are **read-only** with respect to Office: they read its
storage and write only to the folder you name. They never modify, move, or
delete anything in Office. With no arguments, they only print what they find.
The export contains sign-in credentials and connector tokens as well as
conversation text, so treat the output folder as a secret.

```bash
./scripts/export-addin-data.sh                       # macOS: list
# macOS: export; umask 077 makes newly created files owner-only
(umask 077; ./scripts/export-addin-data.sh --out ~/claude-export)
```

```powershell
.\scripts\export-addin-data.ps1                      # Windows: list
# Windows: export
.\scripts\export-addin-data.ps1 -Out "$env:USERPROFILE\claude-export"
```
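
`umask` affects only newly created files, so a folder that already existed keeps
its old permissions. On macOS, a check along these lines can confirm the export
is owner-only. It is a sketch: `check_export_private` is a hypothetical helper,
not one of the plugin's scripts, and it inspects mode bits only, not ACLs.

```bash
# Hypothetical helper: print "private" if nothing under the folder grants
# group or other access; otherwise list the offending paths and return 1.
check_export_private() {
  [ -d "$1" ] || { echo "not a directory: $1" >&2; return 2; }
  # One -perm test per group/other bit works with both BSD and GNU find.
  # Symlinks are skipped; they often report permissive modes of their own.
  loose=$(find "$1" ! -type l \( -perm -040 -o -perm -020 -o -perm -010 \
                              -o -perm -004 -o -perm -002 -o -perm -001 \))
  if [ -n "$loose" ]; then
    printf '%s\n' "$loose"
    return 1
  fi
  echo "private"
}

# Usage: check the folder and strip group/other access if the check fails.
#   check_export_private ~/claude-export || chmod -R go-rwx ~/claude-export
```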

**Changing the add-in does not move or delete the data.** Storage is keyed by
the origin the add-in is served from, not by add-in ID, so replacing the
manifest, reinstalling, and moving between a sideloaded manifest and the store
listing all leave it in place. Export before a machine is rebuilt and,
especially on Windows, before anyone clears the Office add-in cache: the `Wef`
folder holds the add-in's storage as well as the manifest cache.
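
Because the origin (scheme, host, and port) is the storage key, comparing it
across two manifests suggests whether they will see the same data. This is a
minimal sketch with hypothetical helper names and filenames. It assumes each
manifest declares its page as `<SourceLocation DefaultValue="...">` on a single
line.

```bash
# Hypothetical helper: print the distinct origins (scheme://host[:port]) found
# in SourceLocation DefaultValue attributes. Assumes one-line elements.
manifest_origins() {
  grep -o '<SourceLocation[^>]*DefaultValue="[^"]*"' "$1" |
    sed -E 's|.*DefaultValue="(https?://[^/?#"]+).*|\1|' |
    sort -u
}

# Hypothetical helper: succeed only if both manifests yield the same,
# non-empty set of origins.
same_origin() {
  old=$(manifest_origins "$1")
  new=$(manifest_origins "$2")
  [ -n "$old" ] && [ "$old" = "$new" ]
}

# Usage (filenames are placeholders):
#   same_origin old-manifest.xml new-manifest.xml && echo "same origin"
```

The comparison is textual: it does not normalize letter case or an explicit
default port such as `:443`, and it ignores URLs referenced through `resid`.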

See `/claude-for-msft-365-install:export-data` for the exact on-disk paths and
what to check when history looks missing.
